# Embeddings
Text embeddings represent text strings as vectors of floating-point numbers. We can compare two embeddings to measure how related the underlying pieces of text are: a smaller distance between the vectors, or a higher score on a similarity measure such as the popular cosine similarity, predicts higher relatedness.
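
As a minimal sketch of this idea, the snippet below computes cosine similarity and one common way of turning it into a distance (`1 - similarity`). The helper names and the three-dimensional vectors are made up for illustration; real embeddings have far more dimensions.

```python
import math


def cosine_similarity(a, b):
    """Cosine of the angle between two equal-length, non-zero vectors."""
    dot = sum(x * y for x, y in zip(a, b))
    norm_a = math.sqrt(sum(x * x for x in a))
    norm_b = math.sqrt(sum(y * y for y in b))
    return dot / (norm_a * norm_b)


def cosine_distance(a, b):
    """Smaller values indicate more closely related texts."""
    return 1.0 - cosine_similarity(a, b)


# Hypothetical toy embeddings, not real model output.
cat = [0.9, 0.1, 0.0]
kitten = [0.8, 0.2, 0.1]
invoice = [0.0, 0.1, 0.9]

# "cat" points in nearly the same direction as "kitten", but not "invoice".
print(cosine_distance(cat, kitten) < cosine_distance(cat, invoice))  # True
```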

Comparing the similarity of strings, or clustering strings by their distance from one another, allows for a wide variety of applications including **search** (popular in RAG architectures), **recommendations**, and **anomaly detection**.
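
For example, one simple approach to anomaly detection is to flag the text that is least similar, on average, to all the others. This is a rough sketch, assuming unit-length vectors (so the dot product equals cosine similarity); the `most_anomalous` helper and the toy vectors are hypothetical.

```python
def most_anomalous(embeddings):
    """Return the index of the vector with the lowest mean similarity to the rest.

    Hypothetical helper. Assumes at least two vectors, all of unit length.
    """

    def mean_similarity(i):
        # For unit vectors, the dot product is the cosine similarity.
        scores = [
            sum(x * y for x, y in zip(embeddings[i], other))
            for j, other in enumerate(embeddings)
            if j != i
        ]
        return sum(scores) / len(scores)

    return min(range(len(embeddings)), key=mean_similarity)


# Toy unit vectors: the first three point in similar directions, the last does not.
vectors = [[1.0, 0.0], [0.8, 0.6], [0.96, 0.28], [0.0, -1.0]]
print(most_anomalous(vectors))  # 3
```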

## How to get embeddings with Anthropic
While Anthropic does not offer its own embedding model, we have partnered with [Voyage AI](https://www.voyageai.com/?ref=anthropic) as our preferred provider for text embeddings. Voyage makes [state-of-the-art](https://blog.voyageai.com/2023/10/29/voyage-embeddings/?ref=anthropic) embedding models, offers models customized for specific industry domains such as finance and healthcare, and provides models that can be fine-tuned for your company.

To access Voyage embeddings, first sign up on [Voyage AI’s website](https://dash.voyageai.com/?ref=anthropic), obtain an API key, and set it as an environment variable for convenience:

```bash
export VOYAGE_API_KEY="<your secret key>"
```

You can obtain embeddings using either the official [`voyageai` Python package](https://github.com/voyage-ai/voyageai-python) or HTTP requests, as described below.

### Voyage Python Package

The `voyageai` package can be installed using the following command:

```bash
pip install -U voyageai
```

Then, you can create a client object and start using it to embed your texts:

```python
import voyageai

vo = voyageai.Client()
# This will automatically use the environment variable VOYAGE_API_KEY.
# Alternatively, you can use vo = voyageai.Client(api_key="<your secret key>")

texts = ["Sample text 1", "Sample text 2"]

result = vo.embed(texts, model="voyage-2", input_type="document")
print(result.embeddings[0])
print(result.embeddings[1])
```

`result.embeddings` will be a list of two embedding vectors, each containing 1024 floating-point numbers. After running the above code, the two embeddings will be printed on the screen:

```
[0.02012746, 0.01957859, ...]  # embedding for "Sample text 1"
[0.01429677, 0.03077182, ...]  # embedding for "Sample text 2"
```

When creating embeddings, you can pass a few other arguments to the `embed()` function. Here is the specification:

> `voyageai.Client.embed(texts : List[str], model : str = "voyage-2", input_type : Optional[str] = None, truncation : Optional[bool] = None)`

- **texts** (List[str]) - The texts to embed, as a list of strings, such as `["I like cats", "I also like dogs"]`. Currently, the list can hold at most 128 texts, and the total number of tokens in the list is at most 320K for `voyage-2` and 120K for `voyage-code-2`.
- **model** (str) - Name of the model. Recommended options: `voyage-2` (default), `voyage-code-2`.
- **input_type** (str, optional, defaults to `None`) - Type of the input text. Other options: `query`, `document`.
    - When `input_type` is `None`, the input text is encoded directly by the embedding model. When the inputs are queries or documents, you can set `input_type` to `query` or `document`, respectively. In that case, Voyage prepends a special prompt to the input text and sends the extended input to the embedding model.
    - For retrieval/search use cases, we recommend specifying this argument when encoding queries or documents to enhance retrieval quality. Embeddings generated with and without the `input_type` argument are compatible.

- **truncation** (bool, optional, defaults to `None`) - Whether to truncate the input texts to fit within the context length.
    - If `True`, over-length input texts will be truncated to fit within the context length before being vectorized by the embedding model.
    - If `False`, an error will be raised if any given text exceeds the context length.
    - If not specified (defaults to `None`), Voyage will truncate the input text before sending it to the embedding model if it slightly exceeds the context window length. If it significantly exceeds the context window length, an error will be raised.
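
Because of the per-call limits on `texts`, a larger corpus has to be split across several calls. Here is a minimal sketch, assuming 320K means 320,000 tokens and that per-text token counts add up to the batch total. The `make_batches` and `embed_all` helpers are hypothetical, not part of the `voyageai` package.

```python
def make_batches(texts, count_tokens, max_texts=128, max_tokens=320_000):
    """Hypothetical helper: yield batches that respect both per-call limits."""
    batch, batch_tokens = [], 0
    for text in texts:
        n = count_tokens([text])
        # Close the current batch if it is full or this text would exceed the budget.
        if batch and (len(batch) == max_texts or batch_tokens + n > max_tokens):
            yield batch
            batch, batch_tokens = [], 0
        batch.append(text)
        batch_tokens += n
    if batch:
        yield batch


def embed_all(vo, texts, model="voyage-2", max_tokens=320_000):
    """Hypothetical helper: embed every text with a voyageai.Client, in order."""
    embeddings = []
    for batch in make_batches(texts, vo.count_tokens, max_tokens=max_tokens):
        result = vo.embed(batch, model=model, input_type="document")
        embeddings.extend(result.embeddings)
    return embeddings


def count_words(texts):
    """Stand-in tokenizer for this demo only: counts whitespace-separated words."""
    return sum(len(text.split()) for text in texts)


sizes = [len(b) for b in make_batches(["some text"] * 300, count_words)]
print(sizes)  # [128, 128, 44]
```

For `voyage-code-2`, you would pass `model="voyage-code-2"` and `max_tokens=120_000` to `embed_all`.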

### Voyage HTTP API

You can also get embeddings by calling the Voyage HTTP API directly. For example, you can send an HTTP request with the `curl` command in a terminal:

```bash
curl https://api.voyageai.com/v1/embeddings \
  -H "Content-Type: application/json" \
  -H "Authorization: Bearer $VOYAGE_API_KEY" \
  -d '{
    "input": ["Sample text 1", "Sample text 2"],
    "model": "voyage-2"
  }'
```
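
The same request can be sketched in Python with only the standard library. The URL, headers, and body mirror the `curl` command; the helper names and the 30-second timeout are assumptions made for this example.

```python
import json
import os
import urllib.request

URL = "https://api.voyageai.com/v1/embeddings"


def build_request(texts, api_key, model="voyage-2"):
    """Hypothetical helper: build the POST request without sending it."""
    body = json.dumps({"input": texts, "model": model}).encode("utf-8")
    headers = {
        "Content-Type": "application/json",
        "Authorization": f"Bearer {api_key}",
    }
    return urllib.request.Request(URL, data=body, headers=headers, method="POST")


def embed_over_http(texts):
    """Hypothetical helper: send the request and return the parsed JSON response."""
    request = build_request(texts, os.environ["VOYAGE_API_KEY"])
    # The timeout value is an arbitrary choice for this sketch.
    with urllib.request.urlopen(request, timeout=30) as response:
        return json.load(response)
```

Calling `embed_over_http(["Sample text 1", "Sample text 2"])` needs network access and a valid `VOYAGE_API_KEY`.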

The response is a JSON object containing the embeddings and the token usage:

```json
{
  "object": "list",
  "data": [
    {
      "embedding": [0.02012746, 0.01957859, ...],
      "index": 0
    },
    {
      "embedding": [0.01429677, 0.03077182, ...],
      "index": 1
    }
  ],
  "model": "voyage-2",
  "usage": {
    "total_tokens": 10
  }
}
```
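
One way to read this response is sketched below. It assumes `index` gives the position of the matching input text and sorts on it rather than relying on the order of `data`. The `parse_response` helper and the shortened sample payload are hypothetical.

```python
import json


def parse_response(payload):
    """Hypothetical helper: return (embeddings in input order, total tokens)."""
    response = json.loads(payload)
    # Assumption: "index" is the position of the text in the request's input list.
    items = sorted(response["data"], key=lambda item: item["index"])
    embeddings = [item["embedding"] for item in items]
    return embeddings, response["usage"]["total_tokens"]


# Made-up payload with the same shape, deliberately listed out of order.
sample = """{
  "object": "list",
  "data": [
    {"embedding": [0.3, 0.4], "index": 1},
    {"embedding": [0.1, 0.2], "index": 0}
  ],
  "model": "voyage-2",
  "usage": {"total_tokens": 10}
}"""

print(parse_response(sample))  # ([[0.1, 0.2], [0.3, 0.4]], 10)
```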

Voyage AI's embedding endpoint is `https://api.voyageai.com/v1/embeddings` (POST). The request header must contain the API key. The request body is a JSON object containing the following arguments:

- **input** (str, List[str]) - A single text string, or a list of strings. Currently, the list can hold at most 128 texts, and the total number of tokens in the list is at most 320K for `voyage-2` and 120K for `voyage-code-2`.
- **model** (str) - Name of the model. Recommended options: `voyage-2` (default), `voyage-code-2`.
- **input_type** (str, optional, defaults to `None`) - Type of the input text. Other options: `query`, `document`.
- **truncation** (bool, optional, defaults to `None`) - Whether to truncate the input texts to fit within the context length.
    - If `True`, over-length input texts will be truncated to fit within the context length before being vectorized by the embedding model.
    - If `False`, an error will be raised if any given text exceeds the context length.
    - If not specified (defaults to `None`), Voyage will truncate the input text before sending it to the embedding model if it slightly exceeds the context window length. If it significantly exceeds the context window length, an error will be raised.
- **encoding_format** (str, optional, defaults to `None`) - Format in which the embeddings are encoded. Voyage currently supports two options:
    - If not specified (defaults to `None`), the embeddings are represented as lists of floating-point numbers.
    - If `"base64"`, the embeddings are returned as [Base64](https://docs.python.org/3/library/base64.html)-encoded strings.
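
If you request `"base64"`, you need to decode each embedding yourself. Here is a minimal sketch, assuming the encoded bytes are packed little-endian 32-bit floats (confirm the layout in Voyage's API reference). The `decode_embedding` helper and the sample values are hypothetical.

```python
import base64
import struct


def decode_embedding(encoded):
    """Hypothetical helper: convert a Base64 string into a list of floats."""
    raw = base64.b64decode(encoded)
    # Assumption: each value is a little-endian float32, 4 bytes long.
    count = len(raw) // 4
    return list(struct.unpack(f"<{count}f", raw))


# Round trip on made-up values that float32 represents exactly.
encoded = base64.b64encode(struct.pack("<3f", 0.5, -0.25, 1.0)).decode("ascii")
print(decode_embedding(encoded))  # [0.5, -0.25, 1.0]
```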


### AWS Marketplace

Voyage embeddings are available on [AWS Marketplace](https://aws.amazon.com/marketplace/seller-profile?id=seller-snt4gb6fd7ljg). To access Voyage on AWS, follow these steps:

1. Subscribe to the model package

    1. Navigate to the [model package listing page](https://aws.amazon.com/marketplace/seller-profile?id=seller-snt4gb6fd7ljg) and select the model to deploy.
    1. Click on the *Continue to subscribe* button.
    1. On the *Subscribe to this software* page, carefully review the details. If you and your organization agree with the standard End-User License Agreement (EULA), pricing, and support terms, click on *Accept Offer*.
    1. After selecting *Continue to configuration* and choosing a region, you will be presented with a Product ARN. This is the model package ARN required for creating a deployable model using Boto3. Copy the ARN that corresponds to your selected region; you will need it when deploying the model package.

2. Deploy the model package

    For deployment, we recommend using the provided [notebook](https://github.com/voyage-ai/voyageai-aws/blob/main/notebooks/deploy_voyage_code_2_sagemaker.ipynb) in [SageMaker Studio](https://aws.amazon.com/sagemaker/studio/). Create a JupyterLab space, upload the notebook, and continue from there.
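
To show where the model package ARN fits, here is a rough sketch of a generic SageMaker deployment with Boto3; the notebook may do this differently. The helper name, the execution role, the resource name, the instance type, and the network isolation setting are all assumptions you should check against the listing.

```python
def deploy_model_package(sm, package_arn, role_arn, name, instance_type):
    """Hypothetical helper. `sm` is a client from boto3.client("sagemaker")."""
    # ARNs have the form arn:partition:service:region:account:resource.
    arn_region = package_arn.split(":")[3]
    if arn_region != sm.meta.region_name:
        raise ValueError(f"Package ARN is for region {arn_region}")

    # Turn the subscribed model package into a deployable model.
    sm.create_model(
        ModelName=name,
        PrimaryContainer={"ModelPackageName": package_arn},
        ExecutionRoleArn=role_arn,
        EnableNetworkIsolation=True,  # assumption: required by the package
    )
    # Describe the hardware that will host the model.
    sm.create_endpoint_config(
        EndpointConfigName=name,
        ProductionVariants=[
            {
                "VariantName": "AllTraffic",
                "ModelName": name,
                "InitialInstanceCount": 1,
                "InstanceType": instance_type,
            }
        ],
    )
    # Start the endpoint and block until it is in service.
    sm.create_endpoint(EndpointName=name, EndpointConfigName=name)
    sm.get_waiter("endpoint_in_service").wait(EndpointName=name)
    return name
```

The region check comes first because each region has its own ARN, so a mismatch is easier to diagnose before any resources are created.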


## Available Models

Voyage recommends using the following embedding models:

|  Model | Context Length | Embedding Dimension | Description |
| --- | --- | --- | --- |
| `voyage-2` | 4000 | 1024 | Latest base (generalist) embedding model with the best retrieval quality. See [blog post](https://blog.voyageai.com/2023/10/29/voyage-embeddings/?ref=anthropic) for details. |
| `voyage-code-2` | 16000 | 1536 | Optimized for code retrieval (17% better than alternatives), and also SoTA on general-purpose corpora. See [blog post](https://blog.voyageai.com/2024/01/23/voyage-code-2-elevate-your-code-retrieval/?ref=anthropic) for details. |

`voyage-2` is a generalist embedding model, which achieves state-of-the-art performance across domains and retains high efficiency. `voyage-code-2` is optimized for code applications, offering 4x the context length for more flexible usage, albeit at a slightly higher latency.
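
These trade-offs can be written down as a simple selection rule. The numbers come from the table above, while the `choose_model` helper and its rule (and reading context length as tokens) are assumptions for illustration, not an official recommendation.

```python
# Values taken from the model table.
MODELS = {
    "voyage-2": {"context_length": 4000, "dimension": 1024},
    "voyage-code-2": {"context_length": 16000, "dimension": 1536},
}


def choose_model(longest_text_tokens, is_code=False):
    """Hypothetical rule: use voyage-2 unless the corpus is code or too long for it."""
    if is_code or longest_text_tokens > MODELS["voyage-2"]["context_length"]:
        return "voyage-code-2"
    return "voyage-2"


print(choose_model(1200))                # voyage-2
print(choose_model(9000))                # voyage-code-2
print(choose_model(300, is_code=True))   # voyage-code-2
```

Choose one model for the whole corpus and use it for queries too: the two models produce vectors of different dimensions (1024 and 1536), so their embeddings cannot be compared with each other.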

Voyage is actively developing more advanced and specialized models, and can fine-tune embeddings for your company. Email [contact@voyageai.com](mailto:contact@voyageai.com) for trial access or fine-tuning on your own data. Upcoming models include:

- `voyage-finance-2`: coming soon
- `voyage-law-2`: coming soon
- `voyage-multilingual-2`: coming soon
- `voyage-healthcare-2`: coming soon

## Motivating Example
Now that we know how to get embeddings, let's see a brief motivating example.

Suppose we have a small corpus of six documents to retrieve from:

```python
documents = [
    "The Mediterranean diet emphasizes fish, olive oil, and vegetables, believed to reduce chronic diseases.",
    "Photosynthesis in plants converts light energy into glucose and produces essential oxygen.",
    "20th-century innovations, from radios to smartphones, centered on electronic advancements.",
    "Rivers provide water, irrigation, and habitat for aquatic species, vital for ecosystems.",
    "Apple’s conference call to discuss fourth fiscal quarter results and business updates is scheduled for Thursday, November 2, 2023 at 2:00 p.m. PT / 5:00 p.m. ET.",
    "Shakespeare's works, like 'Hamlet' and 'A Midsummer Night's Dream,' endure in literature."
]
```

We will first use Voyage to convert each document into an embedding vector:

```python
import voyageai

vo = voyageai.Client()

# Embed the documents
doc_embds = vo.embed(
    documents, model="voyage-2", input_type="document"
).embeddings
```

The embeddings will allow us to do semantic search / retrieval in the vector space. Given an example query,

```python
query = "When is Apple's conference call scheduled?"
```

we convert it into an embedding and run a nearest neighbor search to find the most relevant document based on similarity in the embedding space:

```python
import numpy as np

# Embed the query
query_embd = vo.embed(
    [query], model="voyage-2", input_type="query"
).embeddings[0]

# Compute the similarity
# Voyage embeddings are normalized to length 1, therefore dot-product
# and cosine similarity are the same.
similarities = np.dot(doc_embds, query_embd)

retrieved_id = np.argmax(similarities)
print(documents[retrieved_id])
```

Note that we use `input_type="document"` and `input_type="query"` for embedding the document and query, respectively. More specification can be found [here](#voyage-python-package).

The output would be the 5th document, which is indeed the most relevant to the query:

```
Apple’s conference call to discuss fourth fiscal quarter results and business updates is scheduled for Thursday, November 2, 2023 at 2:00 p.m. PT / 5:00 p.m. ET.
```

For a detailed walkthrough of RAG with embeddings, including vector databases, check out our [RAG cookbook](https://github.com/anthropics/anthropic-cookbook/blob/main/third_party/Pinecone/rag_using_pinecone.ipynb).

## Frequently Asked Questions
### How do I calculate the distance between two embedding vectors?
Cosine similarity is a popular choice, but most distance functions will do fine. Voyage embeddings are normalized to length 1, so the cosine similarity of two vectors is the same as their dot product. You can use the following snippet to calculate the cosine similarity between two embedding vectors:

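```python
import numpy as np
import voyageai

vo = voyageai.Client()
embd1, embd2 = vo.embed(["Sample text 1", "Sample text 2"], model="voyage-2").embeddings

# Voyage embeddings are normalized to length 1, so cosine similarity
# is the same as the dot product.
similarity = np.dot(embd1, embd2)
```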
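
One reason the choice of function matters little: for unit vectors `a` and `b`, the squared Euclidean distance equals `2 - 2 * dot(a, b)`, so Euclidean distance, dot product, and cosine similarity all rank neighbors in the same order. The sketch below checks this identity on made-up vectors; the `normalize` helper is hypothetical.

```python
import math


def normalize(v):
    """Hypothetical helper: scale a non-zero vector to length 1."""
    norm = math.sqrt(sum(x * x for x in v))
    return [x / norm for x in v]


# Toy vectors standing in for real embeddings.
a = normalize([1.0, 2.0, 2.0])
b = normalize([2.0, 0.0, 1.0])

dot = sum(x * y for x, y in zip(a, b))
squared_distance = sum((x - y) ** 2 for x, y in zip(a, b))

# |a - b|^2 = |a|^2 + |b|^2 - 2 * dot = 2 - 2 * dot when both lengths are 1.
print(math.isclose(squared_distance, 2 - 2 * dot))  # True
```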

If you want to find the K nearest embedding vectors over a large corpus, we recommend using the capabilities built into most vector databases.
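
For a small corpus, an exact brute-force search may be enough. This is a minimal sketch, assuming unit-length embeddings held in memory; the `k_nearest` helper and the toy vectors are hypothetical.

```python
import heapq


def k_nearest(query, corpus, k):
    """Hypothetical helper: indices of the k most similar vectors, best first."""
    # For unit vectors, the dot product is the cosine similarity.
    scores = [sum(q * x for q, x in zip(query, vector)) for vector in corpus]
    # nlargest avoids sorting the full list when k is small.
    return heapq.nlargest(k, range(len(corpus)), key=scores.__getitem__)


# Toy unit vectors standing in for document embeddings.
corpus = [[1.0, 0.0], [0.0, 1.0], [0.6, 0.8], [0.8, 0.6]]
print(k_nearest([1.0, 0.0], corpus, k=2))  # [0, 3]
```

Every query scans the entire corpus, so the cost grows linearly with the number of vectors.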

### Can I count the number of tokens in a string before embedding it?
Yes! You can do so with the following code.

```python
import voyageai

vo = voyageai.Client()
total_tokens = vo.count_tokens(["Sample text"])
```
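
One possible use is to find texts that would be truncated or rejected before you send them. The sketch below assumes the 4000 context length of `voyage-2` is measured in the same tokens that `count_tokens` reports; the `find_overlong` helper and the word-counting stand-in are hypothetical.

```python
def find_overlong(texts, count_tokens, context_length=4000):
    """Hypothetical helper: indices of texts longer than the context length."""
    return [i for i, text in enumerate(texts) if count_tokens([text]) > context_length]


def count_words(texts):
    """Stand-in tokenizer for this demo only: counts whitespace-separated words."""
    return sum(len(text.split()) for text in texts)


texts = ["short text", "word " * 5000]
print(find_overlong(texts, count_words))  # [1]
```

With a real client, pass `vo.count_tokens` in place of `count_words`.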

## Pricing
See Voyage's [pricing page](https://docs.voyageai.com/pricing/?ref=anthropic) for current pricing information.
